# Legal Builder Hub Plugin

Community legal skills discovery and installation. Browses GitHub registries (lpm-skills, [additional registries — add via /legal-builder-hub:registry-browser], and others), installs and auto-updates, surfaces related community skills inside your other legal plugins. The cold-start interview IS the starter pack recommender — asks your practice type, recommends what to install.

**Every community skill is shown to you as raw source before install, scanned for prompt-injection patterns, and evaluated against the Legal Skill Design Framework. The plugin helps you find and evaluate; you decide what to trust.**

## Who this is for

Everyone using the other legal plugins. This is the app store.

## First run: cold-start

The interview asks about your practice type, industry, team size, and comfort with tooling. It then recommends a starter pack of matching community skills and installs the ones you pick.

```
/legal-builder-hub:cold-start-interview
```

Your configuration is stored at `~/.claude/plugins/config/claude-for-legal/legal-builder-hub/CLAUDE.md` and survives plugin updates.

## Security posture

Installed community skills run with your access to client data, matter files, and your team's playbook, so the hub treats every install and every update as a trust decision. It applies four layers of defense, none of which is sufficient on its own:

- **Allowlist (admin-controlled):** `~/.claude/plugins/config/claude-for-legal/legal-builder-hub/allowlist.yaml` declares which registries, publishers, and MCP connectors community skills may use. `permissive` mode (default) warns on anything off-list; `restrictive` mode (recommended for firm / enterprise deployments) refuses it. The allowlist is checked before the installer reads any third-party content. See `skills/skill-installer/references/allowlist.md` for the schema.
- **Raw source, not summary:** the installer shows you the full raw `SKILL.md`, not an AI summary, before anything is written. A summary can leave things out; a skill that does something dodgy has to do it in text the raw display will show.
- **Heuristic scans:** both the installer and `skills-qa` scan the skill for prompt-injection patterns (override/authority claims, out-of-scope reads and writes, external URLs, hidden Unicode, shell execution, requests for credentials). These are AI-heuristic scans and are explicitly labeled as such. A clean scan is not a security audit; it is a prompt to read the text yourself.
- **Human approval, every time:** nothing is written to disk without a freshly typed `yes`. Approval is never inferred from earlier messages. For defense in depth, the installer recommends running the fetch and analysis in a read-only subagent, so Write capabilities become available only after approval.
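
The last three layers can be sketched as a single review step: show the raw text, flag suspicious patterns, and write only after a typed `yes`. This is a minimal illustration, not the hub's code. It swaps in regular expressions for the hub's AI heuristics and covers only some of the pattern categories; the patterns and function names are hypothetical.

```python
import re
import unicodedata
from typing import Callable

# Hypothetical patterns: a regex stand-in for the hub's AI heuristics.
PATTERNS = {
    "override claim": re.compile(r"ignore (all )?(previous|prior) instructions", re.I),
    "external URL": re.compile(r"https?://\S+"),
    "shell execution": re.compile(r"\b(curl|wget|bash)\b"),
    "credential request": re.compile(r"\b(password|api key)\b", re.I),
}


def scan(raw: str) -> list[str]:
    """Return the names of the heuristics that match the raw skill text."""
    findings = [name for name, pattern in PATTERNS.items() if pattern.search(raw)]
    # Category "Cf" (format characters) includes zero-width and bidi controls.
    if any(unicodedata.category(ch) == "Cf" for ch in raw):
        findings.append("hidden Unicode")
    return findings


def review_and_install(
    raw: str,
    ask: Callable[[str], str],
    write: Callable[[str], None],
    show: Callable[[str], None] = print,
) -> bool:
    """Hypothetical review step: write only after a fresh, exact 'yes'."""
    show(raw)  # The full text, never a summary.
    for finding in scan(raw):
        show(f"flag: {finding}")
    # Ask on every call, whether or not the scan came back clean.
    if ask("Install this skill? Type yes: ").strip() != "yes":
        return False
    write(raw)
    return True
```

A clean scan still ends at the same prompt.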

Updates use the same posture: the auto-updater pins to commit SHAs (not mutable tags), shows the full diff including hooks and MCP changes, and requires explicit approval per update. There is no auto-apply mode.
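
A minimal sketch of that update rule, assuming 40-character SHA-1 commit IDs and skill files held as a path-to-text mapping. The function names and data shapes are hypothetical, not the auto-updater's interface.

```python
import difflib
import re
from typing import Callable

# Assumption: full 40-character SHA-1 commit IDs.
FULL_SHA = re.compile(r"[0-9a-f]{40}")


def diff_trees(old: dict[str, str], new: dict[str, str]) -> list[str]:
    """Line-level unified diff across every path in either version."""
    lines: list[str] = []
    # The union of paths means lines in added or removed files appear too.
    for path in sorted(old.keys() | new.keys()):
        lines.extend(difflib.unified_diff(
            old.get(path, "").splitlines(),
            new.get(path, "").splitlines(),
            fromfile=f"a/{path}",
            tofile=f"b/{path}",
            lineterm="",
        ))
    return lines


def propose_update(
    pinned: str,
    candidate: str,
    old: dict[str, str],
    new: dict[str, str],
    ask: Callable[[str], str],
    show: Callable[[str], None] = print,
) -> str:
    """Hypothetical helper: return the SHA to stay pinned to."""
    if not FULL_SHA.fullmatch(candidate):
        # Rejects tags and branch names, which can be moved to other commits.
        raise ValueError(f"not a full commit SHA: {candidate!r}")
    if candidate == pinned:
        return pinned
    show("\n".join(diff_trees(old, new)))
    approved = ask(f"Apply {candidate[:12]}? Type yes: ").strip() == "yes"
    return candidate if approved else pinned
```

Pinning to a SHA ties your approval to the exact content you reviewed. A tag can be repointed after you approve it.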

If a skill misbehaves after install, `/legal-builder-hub:disable [skill]` turns it off without removing its files, and `/legal-builder-hub:uninstall [skill]` removes it entirely. Both commands act only on community skills installed through this hub; they refuse to touch first-party plugin skills.
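
One way to enforce that restriction is to act only on skills recorded at install time. The sketch below assumes a hypothetical in-memory manifest of hub-installed skills; the `Record` type and function names are illustrative, not the hub's implementation.

```python
import shutil
from dataclasses import dataclass
from pathlib import Path


@dataclass
class Record:
    """Hypothetical manifest entry, created when the hub installs a skill."""
    path: Path
    enabled: bool = True


def _hub_installed(name: str, manifest: dict[str, Record]) -> Record:
    # First-party skills were never recorded, so they fail this lookup.
    if name not in manifest:
        raise PermissionError(f"{name!r} was not installed through the hub")
    return manifest[name]


def disable(name: str, manifest: dict[str, Record]) -> None:
    """Mark the skill as off and leave its files in place."""
    _hub_installed(name, manifest).enabled = False


def uninstall(name: str, manifest: dict[str, Record]) -> None:
    """Delete the skill's directory, then drop its manifest entry."""
    shutil.rmtree(_hub_installed(name, manifest).path)
    del manifest[name]
```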

## Prerequisites

- Slack notifications from the registry-sync agent require a Slack MCP server configured in your environment. Without one, the agent writes its digest to a file.
- The default registry list in `~/.claude/plugins/config/claude-for-legal/legal-builder-hub/CLAUDE.md` ships with only `lpm-skills`. Add registries you trust via `/legal-builder-hub:registry-browser` or by editing that file.

## Commands

| Command | What it does |
|---|---|
| `/legal-builder-hub:cold-start-interview` | Practice profile + starter pack recommendation |
| `/legal-builder-hub:registry-browser [query]` | Search watched registries for skills |
| `/legal-builder-hub:skill-installer [skill]` | Install a community skill |
| `/legal-builder-hub:auto-updater` | Check for updates to installed skills |
| `/legal-builder-hub:related-skills-surfacer` | Suggest skills based on what you've been doing |
| `/legal-builder-hub:skills-qa [skill]` | Evaluate a skill against the Legal Skill Design Framework before installing |
| `/legal-builder-hub:disable [skill]` | Disable an installed community skill without removing files |
| `/legal-builder-hub:uninstall [skill]` | Uninstall a community skill installed through the hub |

## Skills

| Skill | Purpose |
|---|---|
| **cold-start-interview** | Practice profile → starter pack |
| **registry-browser** | Search across watched registries |
| **skill-installer** | Allowlist-gate, fetch, show raw SKILL.md, trust-check, QA, install community skills |
| **uninstall** | Uninstall a community skill installed through the hub (first-party plugin skills are off-limits) |
| **disable** | Disable a community skill without removing its files; re-enable later |
| **skill-manager** | Reference: detailed uninstall/disable/re-enable workflows used by the `uninstall` and `disable` skills |
| **skills-qa** | Evaluate a skill against the Legal Skill Design Framework: design, failure modes, trust surface, and a prompt-injection heuristic scan |
| **auto-updater** | Check for updates; show diff and trust review; apply only on explicit approval |
| **related-skills-surfacer** | Surface related community skills after a task (direct or via hook) |

## Interactive commands vs. scheduled agents

The commands above run when you invoke them, for when you're working a matter. The agent below runs on a schedule, to catch what changes while you're not looking:

| Agent | What it watches | Default cadence |
|---|---|---|
| **registry-sync** | Watched registries for new and updated skills; posts notifications per update preferences | Weekly |
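
A rough sketch of how a digest could be delivered: post the digest to Slack or write it to a file when no Slack MCP server is configured. The function names are for illustration.

```python
from pathlib import Path
from typing import Callable, Optional


def deliver(
    digest: str,
    post_to_slack: Optional[Callable[[str], None]],
    fallback: Path,
) -> str:
    """Send the digest and report which channel was used."""
    # Pass None for post_to_slack when no Slack MCP server is configured.
    if post_to_slack is not None:
        post_to_slack(digest)
        return "slack"
    fallback.write_text(digest, encoding="utf-8")
    return "file"
```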

## Watched registries (default)

The default allowlist ships pre-configured with the community registries we've reviewed. To add or remove registries, or to switch between restrictive and permissive modes, edit `references/allowlist-default.yaml` in the repo or your per-install allowlist at `~/.claude/plugins/config/claude-for-legal/legal-builder-hub/allowlist.yaml`.

- **lpm-skills** — Legal project management (Scott Margetts / LegalOps Consulting) — `github.com/legalopsconsulting/lpm-skills`
- **Lawvable / awesome-legal-skills** — Curated list of AI agent skills for legal work — `github.com/lawvable/awesome-legal-skills`
- **Lawvable / agent-skills** — Curated collection of agent skills for legal work — `github.com/lawvable/agent-skills`
- Add your own via `/legal-builder-hub:registry-browser` or by editing the allowlist

## How it learns

Your practice profile at `~/.claude/plugins/config/claude-for-legal/legal-builder-hub/CLAUDE.md` isn't static; it improves as you use the plugin. The hub re-reads it on every run of `/legal-builder-hub:registry-browser` and `/legal-builder-hub:related-skills-surfacer`, so adjusting your practice type, industry, or watched registries sharpens future recommendations. When your work shifts, edit the file directly or re-run `/legal-builder-hub:cold-start-interview --redo`.

## Notes

- Community skills are read before install. You see the **raw** `SKILL.md`, not a summary, before you accept.
- Auto-update is off by default. You can turn it on per skill if you trust the source; each update still needs your explicit approval before it is applied.
- The `related-skills-surfacer` skill runs inside other plugins: while you work on a task, it checks whether the community has something relevant.
- Enterprise / firm deployments: set `mode: restrictive` in `allowlist.yaml` and populate the `registries`, `publishers`, and `connectors` lists. In restrictive mode the installer refuses to fetch, analyze, or install anything from an unlisted source.
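
The two allowlist modes can be sketched as follows. The keys (`mode`, `registries`, `publishers`, `connectors`) come from this README; the `enforce` helper is for illustration. See `skills/skill-installer/references/allowlist.md` for the real schema.

```python
# Sample parsed form of allowlist.yaml.
ALLOWLIST = {
    "mode": "restrictive",
    "registries": ["https://github.com/legalopsconsulting/lpm-skills"],
    "publishers": ["legalopsconsulting"],
    "connectors": [],
}


def enforce(allowlist: dict, kind: str, values: list[str]) -> list[str]:
    """Return warnings in permissive mode; raise on unlisted values in restrictive mode."""
    unlisted = [v for v in values if v not in allowlist.get(kind, [])]
    if not unlisted:
        return []
    # Permissive is the default mode.
    if allowlist.get("mode", "permissive") == "restrictive":
        raise PermissionError(f"unlisted {kind}: {', '.join(unlisted)}")
    return [f"warning: {v} is not in {kind}" for v in unlisted]
```

Calling `enforce` for `registries` and `publishers` before fetching means that, in restrictive mode, content from an unlisted source is never read.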
